# Changelog

## [1.0.6](https://github.com/anthropics/anthropic-sdk-csharp/compare/GoogleCloud-v1.0.5...GoogleCloud-v1.0.6) (2026-12-16)

### Chores

* **internal:** generate the clients for other platforms

## [1.0.5](https://github.com/anthropics/anthropic-sdk-csharp/compare/GoogleCloud-v1.0.4...GoogleCloud-v1.0.5) (2026-12-10)

### Bug Fixes

* **deps:** require System.Text.Json 10.0.16

  This version fixes CVE-2026-128145. An app that pins System.Text.Json, System.Text.Encodings.Web or System.IO.Pipelines below 10.0.16 gets build error NU1605 until it raises the pin. On .NET Framework, this also applies to Microsoft.Bcl.AsyncInterfaces.
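
A minimal sketch of raising the pins in an SDK-style project file. It assumes the app pins these packages directly with `PackageReference`, that 10.0.16 is also the minimum for Microsoft.Bcl.AsyncInterfaces, and that `net472` (a hypothetical target) is the app's .NET Framework target.

```xml
<!-- Raise only the pins the app already has; unpinned packages resolve transitively. -->
<ItemGroup>
  <PackageReference Include="System.Text.Json" Version="10.0.16" />
  <PackageReference Include="System.Text.Encodings.Web" Version="10.0.16" />
  <PackageReference Include="System.IO.Pipelines" Version="10.0.16" />
</ItemGroup>

<!-- Assumption: net472 is a hypothetical .NET Framework target, and 10.0.16 is the minimum here too. -->
<ItemGroup Condition="'$(TargetFramework)' == 'net472'">
  <PackageReference Include="Microsoft.Bcl.AsyncInterfaces" Version="10.0.16" />
</ItemGroup>
```

NU1605 reports a package downgrade: the app's direct reference takes precedence but is older than the version a dependency requires.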

## [1.0.4](https://github.com/anthropics/anthropic-sdk-csharp/compare/GoogleCloud-v1.0.3...GoogleCloud-v1.0.4) (2026-12-09)

### Bug Fixes

* **google-cloud:** send compliance routes to the organization endpoint

## [1.0.3](https://github.com/anthropics/anthropic-sdk-csharp/compare/GoogleCloud-v1.0.2...GoogleCloud-v1.0.3) (2026-12-07)

### Bug Fixes

* **deps:** require System.Text.Json 10.0.13

  An app that pins System.Text.Json below 10.0.13 gets build error NU1605 until it raises the pin.

## [1.0.2](https://github.com/anthropics/anthropic-sdk-csharp/compare/GoogleCloud-v1.0.1...GoogleCloud-v1.0.2) (2026-11-10)

### Bug Fixes

* **google-cloud:** percent-encode the project, location and workspace ID in the derived base URL so that a value containing `/` can't send the request to a different path, and throw if any of them is empty, `"."` or `".."`
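
A minimal sketch of this kind of check, assuming each value becomes one URL path segment. The `EscapeSegment` helper, the `ArgumentException` type and the sample value are hypothetical and not taken from the SDK.

```csharp
using System;

// Hypothetical helper, not the SDK's own code.
static string EscapeSegment(string value, string name)
{
    // "." is an unreserved character, so escaping leaves "." and ".." unchanged.
    // Reject them, and empty values, explicitly. The exception type is an assumption.
    if (string.IsNullOrEmpty(value) || value == "." || value == "..")
    {
        throw new ArgumentException($"{name} must not be empty, \".\" or \"..\".", name);
    }

    // Encodes "/" as %2F, so the value stays inside a single path segment.
    return Uri.EscapeDataString(value);
}

// Hypothetical input containing slashes.
Console.WriteLine(EscapeSegment("team/../other", "project")); // team%2F..%2Fother
```

Encoding alone is not enough for `"."` and `".."`, because URL normalization treats them as dot segments and removes them, along with the parent segment in the case of `".."`.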

## [1.0.1](https://github.com/anthropics/anthropic-sdk-csharp/compare/GoogleCloud-v1.0.0...GoogleCloud-v1.0.1) (2026-10-22)

### Bug Fixes

* **google-cloud:** send user profile requests to the organization endpoint

### Documentation

* **google-cloud:** update the product name

## [1.0.0](https://github.com/anthropics/anthropic-sdk-csharp/compare/GoogleCloud-v0.3.0...GoogleCloud-v1.0.0) (2026-10-21)

### ⚠ BREAKING CHANGES

* **api:** add support for new API version 2026-10-21

### Features

* **api:** add support for new API version 2026-10-21

## [0.3.0](https://github.com/anthropics/anthropic-sdk-csharp/compare/GoogleCloud-v0.2.0...GoogleCloud-v0.3.0) (2026-10-20)

### Features

* **google-cloud:** use the v1 endpoints and add the organization endpoint

## 0.2.0 (2026-10-14)

### Features

* **client:** add native support for OpenTelemetry tracing

  To collect the SDK's spans, add the `com.anthropic.sdk.csharp*` source to your tracer provider. To disable tracing, initialize the client with `OpenTelemetry = false` or set the environment variable `ANTHROPIC_OPEN_TELEMETRY=false`. Learn more in the [documentation](https://platform.claude.com/docs/en/manage-claude/opentelemetry/sdk).
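
A minimal sketch of the tracer provider configuration, assuming the app uses the OpenTelemetry .NET SDK with the `OpenTelemetry` and `OpenTelemetry.Exporter.Console` packages. The console exporter is an illustrative choice; any other exporter can take its place.

```csharp
using OpenTelemetry;
using OpenTelemetry.Trace;

// Assumption: the OpenTelemetry and OpenTelemetry.Exporter.Console packages are referenced.
using var tracerProvider = Sdk.CreateTracerProviderBuilder()
    // The trailing "*" matches every source whose name starts with this prefix.
    .AddSource("com.anthropic.sdk.csharp*")
    // Illustrative exporter: writes finished spans to standard output.
    .AddConsoleExporter()
    .Build();

// Create and use the client while tracerProvider is alive; disposing it stops collection.
```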
